This crate is Anthropic's client library for the [Claude API](https://platform.claude.com/docs/en/api/overview).

> **Public beta.** This SDK is pre-release software licensed under Apache 2.0. Use of the Claude API is governed by your agreement with Anthropic.
>
> As we continue development, there may be breaking changes that require updates to your code.
>
> **We'd love your feedback!** Please share any suggestions, bug reports, feature requests, or general thoughts by [filing an issue](https://github.com/anthropics/anthropic-sdk-rust/issues/new).

```sh
cargo add anthropic
cargo add tokio --features macros,rt-multi-thread # for #[tokio::main]
```

```no_run
use anthropic::{
    Client,
    types::messages::{MessageCreateParams, MessageParam, Model},
};

# #[cfg(feature = "reqwest")]
#[tokio::main]
async fn main() -> anthropic::Result<()> {
    let client = Client::from_env()?; // reads ANTHROPIC_API_KEY

    let params = MessageCreateParams::new(
        Model::ClaudeOpus5_6,
        [MessageParam::user("Hello, Claude")],
        1024,
    );
    let message = client.messages().create(params).await?;

    println!("{}", message.text());
    Ok(())
}
# #[cfg(not(feature = "reqwest"))]
# fn main() {}
```

A failed call returns a [`CallError`]:

```no_run
use anthropic::CallError;

# async fn run(client: anthropic::Client, params: anthropic::types::messages::MessageCreateParams) {
match client.messages().create(params).await {
    Ok(message) => println!("{}", message.text()),
    Err(CallError::Api(e)) => eprintln!("the API returned status {}", e.status()),
    Err(e) => eprintln!("{e}"),
}
# }
```

# Cargo features

| Feature | Enables |
| --- | --- |
| `rustls` (default) | TLS for the default HTTP client, through rustls with aws-lc-rs as its crypto provider. Enables `reqwest`. |
| `log` (default) | The `log` feature of `tracing`, which forwards the crate's [events](#logging) to the `log` crate if no `tracing` subscriber is installed. |
| `admin` | The Admin API, through `client.organization()`, `client.beta().organization()` and `client.beta().compliance()`. |
| `managed-agents` (default) | The [Managed Agents](https://platform.claude.com/docs/en/managed-agents/overview) methods of `client.beta()`: `agents`, `sessions`, `environments`, `deployments`, `deployment_runs`, `vaults`, `memory_stores`, `dreams` and `tunnels`. |
| `rustls-no-provider` | Like `rustls`, but with a crypto provider that your program installs. |
| `native-tls` | Like `rustls`, but with the system's TLS library. |
| `http2` | HTTP/2, where the server supports it. |
| `reqwest` | The default HTTP client, without TLS. Enabled by each TLS feature. Without it, provide your own HTTP client through [`transport`]. |
| `reqwest-0_13` | Configuring the default HTTP client with reqwest 0.13's own types, or passing your own `reqwest::Client`. |
| `rt-tokio` | Timeouts and retry delays through tokio's timer, and the methods that upload from or download to a file. Enabled by `reqwest`. |
| `jiff-0_2`, `time-0_3` | Conversions between [`Timestamp`] or [`Date`] and these crates' types. |
| `vertex` | [`platforms::vertex`], the client for Vertex AI. |
| `google-cloud` | [`platforms::google_cloud`], the client for Claude Models on Google Cloud. |
| `vertex-no-google-auth`, `google-cloud-no-google-auth` | Like `vertex` and `google-cloud`, but without the google-cloud-auth crate. Your program supplies the access tokens. |
| `schemars` | JSON schemas derived from Rust types, for structured outputs ([`parse`](resources::messages::Messages::parse), [`JsonOutputFormat::for_type`](types::messages::JsonOutputFormat::for_type)) and tools ([`Tool::for_type`](types::messages::Tool::for_type), [`Tool::strict_for_type`](types::messages::Tool::strict_for_type)). `BetaTool` and the other beta types have the same methods. |
| `aws` | The client for Claude Platform on AWS, in [`platforms::aws`]. |
| `bedrock` | The clients for Amazon Bedrock, in [`platforms`]. |
| `opentelemetry-0_33` | An OpenTelemetry span for each API call. |
| `foundry` | The client for Claude in Microsoft Foundry, in [`platforms::foundry`]. |
| `test-util` | The `transport::mock` module, `Message::mock` and `beta().webhooks().sign`, for testing code that calls the API. |

Cargo unifies features across the build, so `log` also affects your other dependencies that use `tracing`. The same holds for serde_json's `preserve_order` and `float_roundtrip` features, which this crate always enables.
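
One visible effect of `preserve_order` is the key order of JSON objects: serde_json keeps them sorted without the feature and in insertion order with it. This is a minimal model of the two orders that uses only the standard library; `sorted_keys` and `insertion_keys` are hypothetical names, not part of this crate or of serde_json.

```rust
use std::collections::BTreeSet;

/// Hypothetical helper: key order without `preserve_order` (sorted).
fn sorted_keys<'a>(keys: &[&'a str]) -> Vec<&'a str> {
    let sorted: BTreeSet<&'a str> = keys.iter().copied().collect();
    sorted.into_iter().collect()
}

/// Hypothetical helper: key order with `preserve_order` (insertion order).
fn insertion_keys<'a>(keys: &[&'a str]) -> Vec<&'a str> {
    let mut ordered = Vec::new();
    for &key in keys {
        // A repeated key keeps the position of its first insertion.
        if !ordered.contains(&key) {
            ordered.push(key);
        }
    }
    ordered
}
```

For the keys `model`, `messages` and `max_tokens`, the first function returns them alphabetically and the second in the order given. Code that compares serialized `serde_json::Value` objects as strings may therefore see different output once this crate is in the build.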

Disabling `managed-agents` reduces build time and memory use. Because it is a default feature, turn off the defaults and re-enable the other two:

```sh
cargo add anthropic --no-default-features --features rustls,log
```
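
The command still yields a working HTTP client, because features enable other features. This sketch follows only the links that the feature table states; the crate's manifest may have more. `ENABLES` and `resolve` are hypothetical names for illustration.

```rust
use std::collections::BTreeSet;

/// Assumption: only the "enables" links named in the feature table.
const ENABLES: &[(&str, &str)] = &[
    ("rustls", "reqwest"),
    ("rustls-no-provider", "reqwest"),
    ("native-tls", "reqwest"),
    ("reqwest", "rt-tokio"),
];

/// Hypothetical helper: the requested features and all that they enable.
fn resolve<'a>(requested: &[&'a str]) -> BTreeSet<&'a str> {
    let mut enabled = BTreeSet::new();
    let mut pending = requested.to_vec();
    while let Some(feature) = pending.pop() {
        // `insert` returns false for a feature that was already visited.
        if enabled.insert(feature) {
            for &(from, to) in ENABLES {
                if from == feature {
                    pending.push(to);
                }
            }
        }
    }
    enabled
}
```

Under this model, `resolve(&["rustls", "log"])` also contains `reqwest` and `rt-tokio`, but not `managed-agents`.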

# Logging

The crate logs through [`tracing`](https://docs.rs/tracing) and prints nothing until your program adds a subscriber or a `log` logger.

| Target | Logs |
| --- | --- |
| `anthropic::http` | Retries (`info`), and each request and response with its headers (`debug`). Request header values are redacted, except for a few safe ones. |
| `anthropic::http::body` | Request bodies, and response bodies that are not streamed (`trace`). Known secret JSON fields are redacted, but prompts and personal data are not. To trace everything in the crate except bodies, use the filter `info,anthropic=trace,anthropic::http::body=off`. |
| `anthropic` | Deprecated models and thinking settings (`warn`), lists that end early (`warn`), refusal fallbacks that fail or that have no state (`warn`), invalid response fields that did not fail the call (`info`), and a missing tracer provider (`debug`). |
| `anthropic::credentials` | Failures to refresh a token, credentials that hide others, and unknown settings in profiles. |

Redaction covers only these targets. Logs from other crates can expose credentials, especially at `trace`,
so exclude them wherever logs are shared, for example with the filter `off,anthropic=debug`.
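
To see which level a filter gives a target, here is a simplified model in which the directive with the longest matching target prefix wins and a bare level is the default. It ignores span and field filters and bare target names, and `level_for` is a hypothetical name, not part of this crate or of `tracing`.

```rust
/// Hypothetical helper: the maximum level that `filter` allows for `target`.
/// Assumption: each directive is either `level` or `target=level`.
fn level_for<'a>(filter: &'a str, target: &str) -> Option<&'a str> {
    filter
        .split(',')
        // A bare level has an empty prefix, so it matches every target.
        .map(|directive| directive.split_once('=').unwrap_or(("", directive)))
        .filter(|&(prefix, _)| target.starts_with(prefix))
        // The longest matching prefix is the most specific directive.
        .max_by_key(|&(prefix, _)| prefix.len())
        .map(|(_, level)| level)
}
```

With `off,anthropic=debug`, other crates resolve to `off` and every `anthropic` target to `debug`, which also leaves out the bodies logged at `trace`. If you use `tracing-subscriber` with its `env-filter` feature, `tracing_subscriber::fmt().with_env_filter("off,anthropic=debug").init()` is one way to apply such a filter.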

# Versioning and stability

The crate follows [SemVer as Cargo defines it](https://doc.rust-lang.org/cargo/reference/semver.html).
Items in `beta` modules may change in a minor release.
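
From version 1.0 on, Cargo's default (caret) requirement accepts minor releases, so a program that uses `beta` items may prefer a tilde requirement. This sketch compares the two for full `major.minor.patch` requirements and ignores pre-releases; the function names and version numbers are hypothetical.

```rust
/// A version as (major, minor, patch); tuples compare field by field.
type Version = (u64, u64, u64);

/// Hypothetical helper: does `^base` accept `candidate`?
/// The leftmost non-zero field must stay the same.
fn caret_allows(base: Version, candidate: Version) -> bool {
    let upper = match base {
        (0, 0, patch) => (0, 0, patch + 1),
        (0, minor, _) => (0, minor + 1, 0),
        (major, _, _) => (major + 1, 0, 0),
    };
    base <= candidate && candidate < upper
}

/// Hypothetical helper: does `~base` accept `candidate`?
/// Only the patch field may rise.
fn tilde_allows(base: Version, candidate: Version) -> bool {
    let (major, minor, _) = base;
    base <= candidate && candidate < (major, minor + 1, 0)
}
```

For example, `^1.2.3` accepts 1.3.0, where `beta` items may have changed, while `~1.2.3` does not.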

The minimum supported Rust version rises only in a minor release, and only to a compiler that is at least six months
old. The changelog announces each rise three months ahead. A security fix may shorten both periods, and pre-releases
are exempt from this policy.
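
As a rough estimate of what six months means in compiler releases, this sketch assumes Rust's six-week release cycle and counts six months as 183 days. The name `releases_behind` is hypothetical.

```rust
/// Rust ships a stable release every six weeks.
const CYCLE_DAYS: u32 = 42;
/// Assumption: six months, counted as 183 days.
const MIN_AGE_DAYS: u32 = 183;

/// Hypothetical helper: how many releases before the latest stable one the
/// newest compiler that is old enough lies.
fn releases_behind(days_since_latest: u32) -> u32 {
    let missing = MIN_AGE_DAYS.saturating_sub(days_since_latest);
    // Round up, since a partial cycle still needs one more release.
    (missing + CYCLE_DAYS - 1) / CYCLE_DAYS
}
```

Under these assumptions, a new minimum version is at least four or five releases behind the latest stable compiler, depending on the point in the cycle.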
